# Removal of path-aware `auth_server_metadata` discovery fallback when PRM is unavailable

- **Type:** Deprecation
- **Effective Date:** January 8, 2026

## Summary

As part of our adoption of the [2025-11-25 MCP specification](https://modelcontextprotocol.io/specification/2025-11-25/basic/authorization), Claude.ai no longer attempts path-aware authorization server metadata discovery for MCP servers that do not implement Protected Resource Metadata (PRM).

## Details

Previously, if Protected Resource Metadata (PRM) discovery failed for an MCP server that requires OAuth authentication, Claude.ai fell back to path-aware authorization server metadata discovery. It built the discovery URL by appending the MCP server's path to `/.well-known/oauth-authorization-server` (e.g., `/.well-known/oauth-authorization-server/v1/mcp` for a server at `/v1/mcp`).

This path-aware fallback has been removed. Root-based discovery (`/.well-known/oauth-authorization-server`) and default endpoint conventions (`/authorize`, `/token`, `/register`) remain unchanged.

### Example of current behavior

For an MCP server at `https://mcp.example.com/v1/mcp`:

#### Without PRM

Authorization server metadata discovery tries only the root-based URL:

`https://mcp.example.com/.well-known/oauth-authorization-server`

The path-aware fallback is no longer attempted:

~~`https://mcp.example.com/.well-known/oauth-authorization-server/v1/mcp`~~

If root-based discovery also fails, the client falls back to
[default endpoint conventions](https://modelcontextprotocol.io/specification/2025-03-26/basic/authorization#fallbacks-for-servers-without-metadata-discovery),
which are relative to the server's origin:

- **Authorization:** `https://mcp.example.com/authorize`
- **Token:** `https://mcp.example.com/token`
- **Registration:** `https://mcp.example.com/register`
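
The no-PRM flow above can be sketched as follows. This is a minimal illustration, not Claude.ai's implementation: `resolve_without_prm` and the `fetch_json` callback are hypothetical names, and `fetch_json` is assumed to return `None` whenever a URL yields no usable metadata. The returned keys are the standard OAuth metadata field names.

```python
from typing import Callable, Optional
from urllib.parse import urlsplit


def resolve_without_prm(
    server_url: str,
    fetch_json: Callable[[str], Optional[dict]],  # hypothetical: None on failure
) -> dict:
    """Hypothetical helper: resolve OAuth endpoints when PRM is unavailable."""
    parts = urlsplit(server_url)
    # Keep only the origin; the server's path (e.g. /v1/mcp) is discarded.
    origin = f"{parts.scheme}://{parts.netloc}"

    # Root-based discovery is the only metadata URL attempted.
    metadata = fetch_json(f"{origin}/.well-known/oauth-authorization-server")
    if metadata is not None:
        return metadata

    # Otherwise use the default endpoint conventions, relative to the origin.
    return {
        "authorization_endpoint": f"{origin}/authorize",
        "token_endpoint": f"{origin}/token",
        "registration_endpoint": f"{origin}/register",
    }


# Simulate a server whose root-based discovery fails.
endpoints = resolve_without_prm("https://mcp.example.com/v1/mcp", lambda url: None)
print(endpoints["token_endpoint"])  # https://mcp.example.com/token
```

Because the path is dropped before any request is made, metadata published only under `/.well-known/oauth-authorization-server/v1/mcp` is never seen.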

#### With PRM returning an auth server with a path (recommended)

If the server implements PRM and returns an `authorization_servers` value
with a path (e.g., `https://auth.example.com/oauth/tenant42`), path-aware
discovery still applies. The client derives these URLs from the PRM-provided
URL and tries them in order:

1. `https://auth.example.com/.well-known/oauth-authorization-server/oauth/tenant42`
2. `https://auth.example.com/.well-known/openid-configuration/oauth/tenant42`
3. `https://auth.example.com/oauth/tenant42/.well-known/openid-configuration`
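
As a rough sketch, the three URLs above differ only in where the well-known segment goes: the first two insert it between the origin and the path, and the third appends it after the path. The function name `path_aware_discovery_urls` is hypothetical, and stripping a trailing slash from the path is an assumption.

```python
from urllib.parse import urlsplit


def path_aware_discovery_urls(auth_server_url: str) -> list:
    """Hypothetical helper: candidate URLs for an auth server with a path."""
    parts = urlsplit(auth_server_url)
    origin = f"{parts.scheme}://{parts.netloc}"
    path = parts.path.rstrip("/")  # assumption: a trailing slash is ignored
    if not path:
        raise ValueError("expected an authorization server URL with a path")
    return [
        # Well-known segment inserted between the origin and the path.
        f"{origin}/.well-known/oauth-authorization-server{path}",
        f"{origin}/.well-known/openid-configuration{path}",
        # Well-known segment appended after the path.
        f"{origin}{path}/.well-known/openid-configuration",
    ]


for url in path_aware_discovery_urls("https://auth.example.com/oauth/tenant42"):
    print(url)
```

The input here is the authorization server URL returned by PRM, not the MCP server's own URL.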

#### With PRM returning an auth server at the root

If PRM returns a root-level authorization server
(e.g., `https://auth.example.com/`), the client tries these URLs in order:

1. `https://auth.example.com/.well-known/oauth-authorization-server`
2. `https://auth.example.com/.well-known/openid-configuration`
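
A minimal sketch of the root case, assuming the client stops at the first URL that returns metadata. The names `discover_root_metadata`, `fetch_json`, and `published`, along with the sample metadata, are hypothetical.

```python
from typing import Callable, Optional, Tuple
from urllib.parse import urlsplit


def discover_root_metadata(
    auth_server_url: str,
    fetch_json: Callable[[str], Optional[dict]],  # hypothetical: None on failure
) -> Optional[Tuple[str, dict]]:
    """Hypothetical helper: return the first (url, metadata) pair found."""
    parts = urlsplit(auth_server_url)
    if parts.path.rstrip("/"):
        raise ValueError("expected a root-level authorization server URL")
    origin = f"{parts.scheme}://{parts.netloc}"

    # OAuth metadata is tried first, then OpenID Connect discovery.
    for name in ("oauth-authorization-server", "openid-configuration"):
        url = f"{origin}/.well-known/{name}"
        metadata = fetch_json(url)
        if metadata is not None:
            return url, metadata  # assumption: first success wins
    return None


# Hypothetical provider that publishes only OpenID Connect metadata.
published = {
    "https://auth.example.com/.well-known/openid-configuration": {
        "issuer": "https://auth.example.com/",
    },
}
result = discover_root_metadata("https://auth.example.com/", published.get)
print(result)
```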


### Reference

The current authorization server metadata discovery logic can be found in the [MCP Python SDK](https://github.com/modelcontextprotocol/python-sdk/blob/1a943ad085dac042ccb705ab0ca307cb5de7229b/src/mcp/client/auth/utils.py#L122-L162).

## Who is affected

This change affects MCP servers that do not implement Protected Resource
Metadata (PRM) and relied on path-aware authorization server metadata discovery
(e.g., `/.well-known/oauth-authorization-server/{path}`) instead.
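
One rough way to check a server is to probe its well-known URLs. This sketch assumes PRM is published at the RFC 9728 location (`/.well-known/oauth-protected-resource`, with or without the server's path) and ignores PRM URLs advertised only through a `WWW-Authenticate` header, so treat the result as a hint. The names `http_ok` and `may_be_affected` are hypothetical.

```python
from typing import Callable
from urllib.parse import urlsplit
from urllib.request import urlopen


def http_ok(url: str) -> bool:
    """Hypothetical helper: True if a GET request returns HTTP 200."""
    try:
        with urlopen(url, timeout=5) as response:
            return response.status == 200
    except OSError:  # covers HTTP error statuses, network errors, and timeouts
        return False


def may_be_affected(
    server_url: str, is_published: Callable[[str], bool] = http_ok
) -> bool:
    """Hypothetical helper: no PRM found, but path-aware metadata exists."""
    parts = urlsplit(server_url)
    origin = f"{parts.scheme}://{parts.netloc}"
    path = parts.path.rstrip("/")
    if not path:
        return False  # with no path, the removed fallback equals the root URL

    # Assumption: PRM lives at one of these two well-known locations.
    prm = f"{origin}/.well-known/oauth-protected-resource"
    if is_published(prm + path) or is_published(prm):
        return False

    return is_published(f"{origin}/.well-known/oauth-authorization-server{path}")


# Offline example: the server publishes only the path-aware document.
live_urls = {"https://mcp.example.com/.well-known/oauth-authorization-server/v1/mcp"}
print(may_be_affected("https://mcp.example.com/v1/mcp", lambda u: u in live_urls))  # True
```

Omit the second argument to probe a live server over the network.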


## Action required

If your MCP server's OAuth authentication stopped working after January 8, 2026:

1. **Implement Protected Resource Metadata (PRM):** Update your MCP server to support the standard OAuth discovery flow defined in the [MCP Authorization specification](https://modelcontextprotocol.io/specification/2025-11-25/basic/authorization).

2. **Review your authorization server metadata:** Ensure that the authorization server listed in your PRM `authorization_servers` value publishes metadata with the correct OAuth endpoints.
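
As a starting point for the first step, this minimal WSGI sketch serves a PRM document and points unauthenticated clients to it, using the `resource` field, well-known path, and `resource_metadata` challenge parameter from RFC 9728. It reuses the example URLs from this announcement; `app` and the constant names are hypothetical, and token validation is left out, so every request to the MCP endpoint receives a 401.

```python
import json

# Hypothetical values based on the example URLs; replace with your own.
ORIGIN = "https://mcp.example.com"
MCP_PATH = "/v1/mcp"
PRM_PATH = "/.well-known/oauth-protected-resource" + MCP_PATH
PRM_DOCUMENT = {
    "resource": ORIGIN + MCP_PATH,
    "authorization_servers": ["https://auth.example.com/oauth/tenant42"],
}


def app(environ, start_response):
    """Hypothetical WSGI app that publishes PRM and advertises its URL."""
    path = environ.get("PATH_INFO", "")

    if path == PRM_PATH:
        # Serve the PRM document without requiring authentication.
        start_response("200 OK", [("Content-Type", "application/json")])
        return [json.dumps(PRM_DOCUMENT).encode("utf-8")]

    if path == MCP_PATH:
        # Assumption: no token check here, so the challenge is always sent.
        challenge = f'Bearer resource_metadata="{ORIGIN}{PRM_PATH}"'
        start_response("401 Unauthorized", [("WWW-Authenticate", challenge)])
        return [b""]

    start_response("404 Not Found", [("Content-Type", "text/plain")])
    return [b"Not found"]
```

To try it locally, run `wsgiref.simple_server.make_server("127.0.0.1", 8000, app).serve_forever()` and request `/.well-known/oauth-protected-resource/v1/mcp`.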

## Resources

- [MCP Authorization Specification (2025-11-25)](https://modelcontextprotocol.io/specification/2025-11-25/basic/authorization)
- [Protected Resource Metadata](https://modelcontextprotocol.io/specification/2025-11-25/basic/authorization#2-3-1-protected-resource-metadata)

## Questions

If you have questions about this change or need assistance migrating your MCP server, please open an issue in this repository.
