# Reduced MCP session initialization overhead

- **Type:** Improvement
- **Status:** Draft - needs comms review

## Summary

We've reduced the number of initialization handshakes Claude.ai performs when it connects to MCP servers.

## Details

Claude.ai now makes fewer round trips during MCP session setup, so connections to MCP servers are established faster.
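
If you run an MCP server and want to observe this on your side, one option is to count handshakes in your request logs, since an MCP handshake begins with a JSON-RPC `initialize` request from the client. The following is a minimal sketch, assuming your server logs each incoming message as one JSON object per line. The log format, the `count_handshakes` helper, and the sample messages are hypothetical and are not part of Claude.ai or any MCP SDK.

```python
import json
from typing import Iterable


def count_handshakes(log_lines: Iterable[str]) -> int:
    """Hypothetical helper: count `initialize` requests in a message log.

    Assumption: each non-blank line is one JSON-RPC message (a JSON object).
    """
    count = 0
    for line in log_lines:
        line = line.strip()
        if not line:
            continue  # skip blank lines
        message = json.loads(line)
        # Match the method name exactly, so the follow-up
        # `notifications/initialized` message is not counted as a handshake.
        if message.get("method") == "initialize":
            count += 1
    return count


# Hypothetical sample log; `params` are omitted for brevity.
sample_log = [
    '{"jsonrpc": "2.0", "id": 1, "method": "initialize"}',
    '{"jsonrpc": "2.0", "method": "notifications/initialized"}',
    '{"jsonrpc": "2.0", "id": 2, "method": "tools/list"}',
]

print(count_handshakes(sample_log))  # prints 1
```

Comparing this count across similar workloads may give a rough picture of handshake volume, though it does not measure connection time directly.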

## Action Required

No action required. This is a performance improvement.

## Resources

- [MCP Connector Documentation](https://platform.claude.com/docs/en/agents-and-tools/mcp-connector)
