# Streamable HTTP recommended for new MCP servers

**Type:** Deprecation

**Status:** Draft - needs comms review

## Summary

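We recommend that all new MCP servers use the Streamable HTTP transport instead of the older SSE (Server-Sent Events) transport. This applies to the standalone HTTP+SSE transport only; Streamable HTTP servers can still use SSE to stream individual responses.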

## Details

Claude.ai's MCP integration is being optimized for Streamable HTTP as its primary transport. SSE servers will continue to work, but their functionality may degrade over time, including:

- Reduced session persistence
- More frequent re-initialization
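
For context on how sessions and re-initialization relate under Streamable HTTP, here is a minimal in-memory sketch. It follows the session rules in revision 2025-11-25 of the MCP specification: the server may issue an `Mcp-Session-Id` at initialization, answers 400 when a required ID is missing and 404 when it is unknown, and the client re-initializes after a 404. Revision 2026-07-28 removes protocol-level sessions, the `Mcp-Session-Id` header, and the `initialize` handshake. `SessionStore` and `call_with_reinit` are hypothetical names, and this is not a description of Claude.ai's internals.

```python
import uuid


class SessionStore:
    """Hypothetical server-side table of active Mcp-Session-Id values."""

    def __init__(self):
        self._sessions = set()

    def handle(self, method, session_id=None):
        """Return (http_status, session_id) for one incoming request."""
        if method == "initialize":
            # Initialization creates a fresh session ID for the client to reuse.
            new_id = uuid.uuid4().hex
            self._sessions.add(new_id)
            return 200, new_id
        if session_id is None:
            return 400, None  # Assumption: this server requires a session ID.
        if session_id not in self._sessions:
            return 404, None  # Unknown or terminated session.
        return 200, session_id

    def terminate(self, session_id):
        """Drop a session, for example after a timeout."""
        self._sessions.discard(session_id)


def call_with_reinit(store, method, session_id):
    """Hypothetical client helper: on 404, re-initialize and retry once."""
    status, _ = store.handle(method, session_id)
    if status == 404:
        # Start a new session without the old ID. The follow-up
        # "initialized" notification is omitted here for brevity.
        _, session_id = store.handle("initialize")
        status, _ = store.handle(method, session_id)
    return status, session_id
```

Each lost session costs the client at least one extra initialization round trip, which is why shorter-lived sessions tend to mean more frequent re-initialization.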

## Action Required

- **New servers**: Use the Streamable HTTP transport
- **Existing SSE servers**: Consider migrating to Streamable HTTP
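
To show the shape of the target transport, here is a minimal sketch of a stateless Streamable HTTP endpoint using only the Python standard library. It targets revision 2025-11-25 of the MCP specification, which uses the `initialize` handshake; revision 2026-07-28 removes that handshake. The `/mcp` path, port, allowed origin, server name, and helper names are assumptions for illustration. Authentication, sessions, streaming responses, and protocol-version header checks are left out, so an official MCP SDK is likely the better starting point for production servers.

```python
import json
from http.server import BaseHTTPRequestHandler, ThreadingHTTPServer

PROTOCOL_VERSION = "2025-11-25"  # Last revision with the initialize handshake.
ALLOWED_ORIGINS = {"http://localhost:8000"}  # Assumption: local testing only.


def handle_message(message):
    """Hypothetical dispatcher: return (http_status, JSON-RPC reply or None)."""
    if "id" not in message or "method" not in message:
        return 202, None  # Notifications and responses get 202 with no body.
    reply = {"jsonrpc": "2.0", "id": message["id"]}
    if message["method"] == "initialize":
        reply["result"] = {
            "protocolVersion": PROTOCOL_VERSION,
            "capabilities": {},
            # Hypothetical server name and version.
            "serverInfo": {"name": "example-server", "version": "0.1.0"},
        }
    elif message["method"] == "ping":
        reply["result"] = {}
    else:
        reply["error"] = {"code": -32601, "message": "Method not found"}
    return 200, reply


class McpHandler(BaseHTTPRequestHandler):
    def do_POST(self):
        if self.path != "/mcp":  # Assumption: the single MCP endpoint path.
            return self.send_error(404)
        origin = self.headers.get("Origin")
        if origin is not None and origin not in ALLOWED_ORIGINS:
            return self.send_error(403)  # Guards against DNS rebinding.
        try:
            length = int(self.headers.get("Content-Length", 0))
            message = json.loads(self.rfile.read(length))
        except ValueError:
            return self.send_error(400)  # Bad length or malformed JSON.
        if not isinstance(message, dict):
            return self.send_error(400)  # One JSON-RPC object per POST.
        status, reply = handle_message(message)
        body = b"" if reply is None else json.dumps(reply).encode("utf-8")
        self.send_response(status)
        if body:
            self.send_header("Content-Type", "application/json")
        self.send_header("Content-Length", str(len(body)))
        self.end_headers()
        self.wfile.write(body)

    def do_GET(self):
        # This sketch offers no server-initiated SSE stream.
        self.send_error(405)


def serve(port=8000):
    """Listen on localhost only until interrupted."""
    ThreadingHTTPServer(("127.0.0.1", port), McpHandler).serve_forever()
```

Calling `serve()` starts the endpoint at `http://127.0.0.1:8000/mcp`. The main difference for a migrating server is that one endpoint handles all client messages, rather than an SSE endpoint paired with a separate POST endpoint.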

## Resources

- [MCP Connector Documentation](https://platform.claude.com/docs/en/agents-and-tools/mcp-connector)
- [MCP Specification - Transports](https://spec.modelcontextprotocol.io)
